How Curative is building a national provider network with agents on Claude

Curative’s deal-making agent negotiates 2,000+ provider contracts a week.

Article
Oct 5, 2026

How Cresta turned CX expertise into an agent builder on the Claude Agent SDK

See how Cresta built Conductor, an agent that builds other agents, on the Claude Agent SDK, and how the team evaluates it with every new Claude model.

Claude Platform

Article
Aug 26, 2026

How Warp builds self-improving agents on Claude

Learn how Warp devised a simple development pattern that anyone can use to create self-improving agents.

Claude Platform

Article
Jul 22, 2026

How Outtake built a cyber investigator on Claude

How Outtake keeps multi-hour agent sessions on track to uncover attack network operations.

Claude Code, Claude Platform

Article
May 27, 2026

How CodeRabbit used Claude to build an agent orchestration system

CodeRabbit built a layer on Claude that sits between a coding request and a coding agent, producing a structured coding plan the team can review before any code gets generated.

Claude Code

Article
Apr 30, 2026

How Kepler built verifiable AI for financial services with Claude

Inside a platform that indexes 26M+ SEC filings, earnings call transcripts, IR presentations, consensus estimates, and private data across 14,000+ companies and 27 global markets, plus a look at how its team built AI that validates every number against the exact filing, page, and line item.

Claude Platform

Article
Apr 8, 2026

How Carta Healthcare gets AI to reason like a clinical abstractor

Inside a clinical data abstraction platform processing 22,000 surgical cases a year, and how the team reached 99% accuracy by getting context engineering right.

Claude Platform