Claude Resources

Notes from the Field

In our Notes from the Field series, Anthropic's forward deployed engineers share best practices from real customer deployments. Each post takes what they've learned from putting Claude into production and distills it into steps your own team can follow.

01 Start here

How Anthropic's engineers turn ideas into AI agents

The process our forward deployed engineers use in large enterprises to take agents from use case intake through design, evals, and sign-off to production.

Article | Nov 13, 2026

Building always-on agents

Always-on agents run indefinitely, deciding how and when to act across many sessions. This guide walks through their core primitives and how they fit together.

Claude Platform
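
As a rough illustration of acting across many sessions, here is a minimal sketch, assuming each session reloads state from a JSON file and chooses its own next wake-up time. The function names, the state layout, and the backoff rule in decide are all hypothetical; they are not the primitives the guide describes, and decide is a plain stand-in for a model call.

```python
import itertools
import json
import tempfile
import time
from pathlib import Path

MAX_DELAY = 8  # Assumption: hypothetical cap on idle wait, in seconds.


def load_state(path):
    """Restore what earlier sessions recorded, or start fresh."""
    if path.exists():
        return json.loads(path.read_text())
    return {"handled": [], "delay": 1}  # Hypothetical state layout.


def decide(state, pending):
    """Hypothetical stand-in for a model call: pick a task and a wait time."""
    if pending:
        return pending[0], 1  # Work is queued, so check back soon.
    return None, min(state["delay"] * 2, MAX_DELAY)  # Idle, so back off.


def run_session(path, inbox):
    """One session: load state, act at most once, save state, return the wait."""
    state = load_state(path)
    pending = [task for task in inbox if task not in state["handled"]]
    task, delay = decide(state, pending)
    if task is not None:
        state["handled"].append(task)  # A real agent would do the work here.
    state["delay"] = delay
    path.write_text(json.dumps(state))
    return delay


def run_agent(path, fetch_inbox, sleep=time.sleep, max_sessions=None):
    """Run sessions back to back; max_sessions=None means run indefinitely."""
    for n in itertools.count():
        if max_sessions is not None and n >= max_sessions:
            return
        sleep(run_session(path, fetch_inbox()))


# Demo: record the requested waits instead of actually sleeping.
delays = []
with tempfile.TemporaryDirectory() as tmp:
    state_path = Path(tmp) / "state.json"
    run_agent(state_path, lambda: ["a", "b"], delays.append, max_sessions=6)
    final_state = load_state(state_path)
print(delays)  # [1, 1, 2, 4, 8, 8]
```

Because nothing carries over between sessions except the saved file, a restarted process in this sketch picks up where the last session left off.
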

Article | Oct 22, 2026

Building agents: When to fold subagents into your main agent loop

When building agents on Claude Platform, relying less on subagents and more on progressively disclosed context and tools can improve quality while reducing cost and latency. Here’s when and how to migrate.

Claude Platform
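
One way to picture progressive disclosure is the minimal sketch here, assuming the main agent starts with one-line summaries and loads a capability's full instructions and tools only when a task calls for them. The Capability and MainAgent classes, the catalog entries, and the tool names are hypothetical and are not a Claude Platform API.

```python
from dataclasses import dataclass


@dataclass(frozen=True)
class Capability:
    """Hypothetical unit of work that might otherwise be a subagent."""
    summary: str       # Always visible to the main agent.
    instructions: str  # Visible only after the capability is loaded.
    tools: tuple       # Exposed only after the capability is loaded.


# Assumption: illustrative catalog entries and tool names.
CATALOG = {
    "billing": Capability(
        "Refunds and invoices",
        "Confirm the order exists before issuing a refund.",
        ("lookup_order", "issue_refund"),
    ),
    "shipping": Capability(
        "Delivery status",
        "Quote the carrier's latest scan, not an estimate.",
        ("track_package",),
    ),
}


class MainAgent:
    """Hypothetical single loop whose context grows on demand."""

    def __init__(self, catalog):
        self.catalog = catalog
        self.loaded = []

    def load(self, name):
        """Disclose one capability; loading it twice has no extra effect."""
        if name not in self.catalog:
            raise KeyError(name)
        if name not in self.loaded:
            self.loaded.append(name)

    def context(self):
        """Summaries for everything, full instructions only for loaded items."""
        lines = [f"{name}: {cap.summary}" for name, cap in self.catalog.items()]
        lines += [self.catalog[name].instructions for name in self.loaded]
        return "\n".join(lines)

    def tools(self):
        """The loader tool plus the tools of loaded capabilities."""
        extra = [t for name in self.loaded for t in self.catalog[name].tools]
        return ["load"] + extra


agent = MainAgent(CATALOG)
before = agent.tools()
agent.load("billing")
print(before)         # ['load']
print(agent.tools())  # ['load', 'lookup_order', 'issue_refund']
```

In this sketch the billing work stays in the same loop rather than being handed off to a separate agent, and the unused shipping instructions never enter the context.
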

Article | Sep 23, 2026

How to prepare for AI-driven code modernization projects

A guide to organizing AI-driven code modernization projects for critical systems and regulated enterprises.

Claude Code

© 2026 Anthropic PBC
