Building agents: When to fold subagents into your main agent loop

When building agents on Claude Platform, using fewer subagents and relying instead on progressively disclosed context and tools can improve quality while reducing cost and latency. Here’s when and how to migrate.
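
One way to picture progressive disclosure is the minimal sketch below, which assumes a single agent loop that always sees a one-line summary of each tool and pulls in the full instructions only when it needs them. The `Tool` and `ToolCatalog` classes and the two example tools are hypothetical names for illustration, not part of any Claude Platform API.

```python
from dataclasses import dataclass, field


@dataclass(frozen=True)
class Tool:
    """Hypothetical tool record (assumption, not a real API type)."""
    name: str
    summary: str  # short line that is always visible to the agent
    details: str  # full instructions, shown only after the tool is loaded


@dataclass
class ToolCatalog:
    """Hypothetical catalog that discloses tool details on demand."""
    tools: dict[str, Tool]
    loaded: list[str] = field(default_factory=list)

    def load(self, name: str) -> None:
        # Reject unknown tools, and ignore repeat loads of the same tool.
        if name not in self.tools:
            raise KeyError(name)
        if name not in self.loaded:
            self.loaded.append(name)

    def context(self) -> str:
        # Summaries for every tool, then details for loaded tools only.
        lines = [f"{t.name}: {t.summary}" for t in self.tools.values()]
        lines += [self.tools[name].details for name in self.loaded]
        return "\n".join(lines)


# Hypothetical tools that might otherwise each be given to a subagent.
catalog = ToolCatalog({
    "search_logs": Tool("search_logs", "query service logs",
                        "search_logs takes a service name and a time range."),
    "open_ticket": Tool("open_ticket", "file a support ticket",
                        "open_ticket takes a title, a body, and a priority."),
})

before = catalog.context()   # summaries only
catalog.load("search_logs")  # the main loop decides it needs this tool
after = catalog.context()    # summaries plus the search_logs details
```

Under these assumptions, the context grows only by the details the task actually uses, and the work stays in one loop instead of being handed off to a separate agent.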

Article
Apr 30, 2026

Building AI agents for the enterprise

In this guide, we share how leading organizations are using agents to transform their work today, and how Claude Cowork brings these capabilities to every team.

Claude Cowork

Article
Jun 10, 2026

The evolution of agentic surfaces: building with Claude Managed Agents

As model intelligence and agentic harnesses evolve, Anthropic's Claude Managed Agents lets teams build and deploy agents in production reliably and at scale. Here’s why and how teams are using it.

Claude Platform

Article
Apr 10, 2026

Multi-agent coordination patterns: Five approaches and when to use them

Five multi-agent coordination patterns, their trade-offs, and when to evolve from one to another.

Claude Platform

Article
Apr 22, 2026

Building agents that reach production systems with MCP

Claude Platform

Webinar
On demand

How to ship and scale agents with Claude Managed Agents

Build and ship a working incident-investigator agent on Anthropic's Managed Agents platform: define an Agent, Environment, and…

Claude Managed Agents

Article
Nov 13, 2026

Building always-on agents

Always-on agents run indefinitely, deciding how and when to act across many sessions. This guide walks through their core primitives and how they fit together.

Claude Platform

Article
Dec 7, 2026

How Anthropic's engineers turn ideas into AI agents

The process our forward-deployed engineers use to take agents through use case intake, design, evals, and sign-off, and into production at large enterprises.

Claude Platform

Article
Apr 2, 2026

Agent Harness Design: 3 Patterns for Harnessing Claude's Intelligence

Building applications that balance intelligence, latency, and cost.

Claude Platform

Article
Jan 23, 2026

Building multi-agent systems: When and how to use them

While single-agent systems handle most enterprise workflows effectively, multi-agent architectures can unlock additional value for your organization. Learn when and how to use them.

Claude Platform 1 more: Claude Code
Article
Dec 14, 2026

Don't let infrastructure slow down your agent build

Enterprise agent projects are rarely delayed because the agent is too hard to build. More often, they are blocked on data, access, and infrastructure.

Claude Platform