How the Claude Code team does code review

How do you review code at the volume agents produce it? The Claude Code team shares its review process, from Claude verifying its own work to risk-tiered human approval, plus a checklist for adopting it.

Article
Dec 17, 2026

The path to an AI-native SDLC: where and how to start

The prerequisites and three steps for getting started: agree on targets, find your biggest bottleneck, and fix it with one team.

Claude Code
Article
Dec 16, 2026

How the Claude Code team uses Artifacts

Some artifacts serve a short-term purpose; others become lasting tools a team comes back to. This is how the Claude Code team tells them apart and keeps the lasting ones up to date.

Article
Dec 16, 2026

Rethinking Claude Code best practices

Our best practices have moved from the prompt to your setup. Here’s how to configure long-running sessions that are more secure, stay on task, and produce code that passes your checks.

Claude Code
Article
May 14, 2026

How Claude Code works in large codebases: Best practices and where to start

The most successful Claude Code deployments share a set of recognizable patterns across configurations, tooling, and org structure. This article is part of Claude Code at scale, a new series covering best practices for engineering organizations building with Claude Code at enterprise scale.

Claude Code
Article
Jun 18, 2026

Steering Claude Code: when to use CLAUDE.md, skills, hooks, and subagents

Claude Code
Article
Jun 3, 2026

Running an AI-native engineering org

At Code w/ Claude SF 2026, Fiona Fung, Director of Engineering for Claude Code and Claude Cowork, walked through how the team’s processes and structure changed once agentic coding became the default way of working.

Claude Code
Webinar
On demand

Claude Code: Foundations

New to Claude Code? You’re in the right place. Join Anthropic's Claude Code specialist team for a hands-on introduction to…

Claude Code
Article
Jul 16, 2026

How Anthropic runs large-scale code migrations with Claude Code

A step-by-step guide to running large code migrations with AI agents, including Bun's million-line Zig-to-Rust port.

Claude Code
Article
Aug 21, 2026

The AI-native SDLC playbook

How to transform your software development lifecycle with AI, stage by stage.

Claude Enterprise 2 more: Claude Code and Claude Tag
Article
Jul 24, 2025

How Anthropic teams use Claude Code

Teams across Anthropic use Claude Code for everything from debugging production issues and navigating unfamiliar codebases to building custom automation tools. Here's how.

Claude Code
Article
Dec 8, 2026

Our PRs doubled every 45 days. Here's how code review kept up.

How we decide which changes need a human reviewer. Across the Claude Code CLI and the Claude apps, reverts fell by about two-thirds while we landed more than seven times as many changes.

Claude Code
Article
Dec 3, 2026

Understanding the business value of Claude Code

We share findings from an Anthropic-sponsored IDC study of how four enterprises use Claude Code across the software development lifecycle and the value they have realized.

Claude Code
Article
Jun 30, 2026

Loop engineering: Getting started with loops

Learn how the Claude Code team defines agentic loops, with practical guidance on progressing from turn-based to goal-based, time-based, and proactive loops, and on when to use each.

Claude Code