Maximizing the value of your Claude Code sessions

How to run efficient sessions that get the most value from every token.

Article
Dec 17, 2026

How to evaluate new models: four best practices from six teams

Optiver, Rogo, Deloitte, Walleye Capital, Factory, and Box on building evals from real work and finding the right balance between quality and cost.

Article
Aug 4, 2026

A guide to cost visibility and control in Claude

Learn how to optimize costs on Claude Enterprise with cost controls for IT admins.

Claude Enterprise

Article
Sep 8, 2026

Reducing cost and improving performance with Claude Platform

Tuning prompt caching, instructions, and effort can reduce Claude's cost without sacrificing application performance.

Claude Platform

Article
Jul 24, 2026

Claude models explained: choosing the best model for your use case

Claude Code 4 more: Claude Cowork, Claude Design, Claude Enterprise, and Claude Platform
Webinar
Upcoming | Multiple dates

Controlling Cost and Maximizing Value: Guidance for Enterprise Admins

Join Anthropic for a practical session on Claude Enterprise cost controls and value realization. In 45 minutes we'll walk…

Claude Enterprise

Article
Jul 7, 2026

Choosing a Claude model and effort level in Claude Code

Claude Code

Article
Apr 9, 2026

The advisor strategy: Give agents an intelligence boost

Pair Opus as an advisor with Sonnet or Haiku as an executor, and get near-Opus-level intelligence in your agents at a fraction of the cost.

Claude Platform

Article
Oct 27, 2026

Manage costs and demonstrate ROI for Claude Code on Google Cloud

Best practices for managing costs and measuring return on investment for Claude Code on Google Cloud.

Claude Code

Article
Jul 2, 2026

Giving admins more visibility and control over Claude spend

New analytics and cost controls are available for Claude Enterprise.

Claude Enterprise

Article
Dec 14, 2026

Introducing a model router for Claude Enterprise

Claude Enterprise 1 more: Claude apps