
The enterprise guide to securing coding agents
How security and technical leaders can understand and bound risk as they scale Claude Code
Deploying AI from pilot to production
In this guide, written with Accenture, we share seven considerations for taking enterprise AI from pilot to production, and the decisions leadership needs to make to get there.
Building effective human-agent teams
The way we work with AI is evolving from a single-player to a multiplayer experience, in which humans and agents work as a team toward shared goals. We share examples of this new way of working in action.
Zero risk isn't the job: a CISO's guide to agentic AI
Anthropic's Deputy CISO, Jason Clinton, shares the lessons his team learned while adopting agentic AI, along with the risk assessment framework they've developed for building and deploying agents securely.
How enterprises are building AI agents in 2026
How are organizations deploying AI agents today, and what's in store for tomorrow? We surveyed over 500 technical leaders across industries to find out.
Deploying Claude Cowork across the Enterprise — with PayPal
Rolling Claude Cowork out to a handful of early adopters is one thing. Rolling it out to an entire organization is another. This…