The AI-native SDLC playbook

How to transform your software development lifecycle with AI, stage by stage.

Article
May 27, 2026

Zero Trust for AI agents

We share a security framework for deploying autonomous AI agents in the enterprise, covering the new threat landscape, a tiered Zero Trust architecture, and defensive operations built for AI-accelerated attacks.

Claude Security

Article
Nov 23, 2026

The enterprise guide to securing coding agents

How security and technical leaders can understand and bound risk as they scale Claude Code.

Claude Code

Article
May 14, 2026

How Claude Code works in large codebases: Best practices and where to start

The most successful Claude Code deployments share a set of recognizable patterns across configurations, tooling, and org structure. This article is part of Claude Code at scale, a new series covering best practices for engineering organizations building with Claude Code at enterprise scale.

Claude Code

Article
Sep 29, 2026

Agents you can coach: how Asana builds human-agent teams with Claude

Arnab Bose, Chief Product Officer at Asana, on how Asana runs AI agents as teammates with scoped roles, shared memory, and work that everyone can see.

Claude Platform

Article
Aug 20, 2026

How monday.com transformed its platform into an agent-first product where humans and agents collaborate

After hitting a ceiling with add-on AI features, monday.com rebuilt its platform around Claude. Two months and five million agent interactions later, its team shares five lessons from the transition to an agent-first product.

Claude Enterprise

Article
Jul 16, 2026

How Anthropic runs large-scale code migrations with Claude Code

A step-by-step guide to running large code migrations with AI agents, including Bun's million-line Zig-to-Rust port.

Claude Code