Deploying Claude across financial services
In this guide, we share how financial services firms are using Claude to compress their most time-consuming work, with customer examples and a practical adoption roadmap.
Morgan Stanley works with Claude to investigate financial differences and help fund administration
Morgan Stanley worked with Anthropic to create agents that trace information and investigate exceptions, giving finance and fund specialists more time for work that requires their judgment.
Claude for Financial Advisors
Financial advisors can now connect Claude to the custodians, portfolio platforms, CRMs, and planning tools they depend on, and use new skills tailored to their daily work.
How Anthropic's finance team uses Claude to shape the narrative behind the numbers
Alice Fong, of the corporate finance and strategy team at Anthropic, shares how she uses Claude to maintain a single coherent financial narrative for the CFO and board and to free up 10 to 20 hours a week for higher-impact work.
T. Rowe Price brings more of Claude to its investment process
T. Rowe Price's portfolio managers and analysts are working with Claude and Claude Cowork on fundamental research, and its developers are building investment tools with Claude Code.
Claude for Financial Services: Putting agents to work
A practitioner’s session on Claude’s capabilities for financial services. We’ll show Claude taking on the analyst-…