Building an AI-native revenue organization
In this guide, we share how revenue leaders can roll out Claude across a sales organization, including the setup decisions, a three-phase rollout plan, and an ROI measurement framework.
Bringing Salesforce into Claude
Sellers can now research companies, prep for calls, review pipeline, and draft CRM updates with our new Salesforce in Claude plugin.
How an Anthropic sales leader uses Claude Cowork to run a 4,000-account book
Travis Bryant, Head of US Mid-Market GTM at Anthropic, shares how he uses Claude Cowork to prepare customer briefs, pull weekly forecasts, and score 4,000 accounts overnight, a territory-scoring exercise that used to take cross-functional teams hundreds of hours.
How Anthropic's business development team uses Claude to run inbound and outbound at scale
John Albert, a business development rep at Anthropic, shares how his team uses Claude to research account books, draft customer replies, and address the ad-hoc requests that used to queue behind data teams.
How Anthropic’s sales team run their week with Cowork
Two members of Anthropic's sales team, Travis Bryant, Head of US Mid-Market GTM, and Brittney Tong, Growth Account Executive,…