The Claude Tag guide for startups

How leading startups use Claude Tag to ship faster and scale operations.

Article
Aug 20, 2026

The Claude Code guide for startups

How fast-growing startups use Claude Code to ship: five operating principles drawn from interviews with more than a dozen companies.

Claude Code

Article
Aug 26, 2026

How Warp builds self-improving agents on Claude

Learn how Warp devised a simple development pattern that anyone can use to create self-improving agents.

Claude Platform

Article
May 14, 2026

The founder's playbook: Building an AI-native startup

We share how founders are using AI at every stage of the startup journey, with practical exercises, frameworks, and prompts for using Claude.

Claude Cowork 3 more: Claude Platform, Claude Code, and Claude apps
Article
Nov 10, 2026

How Curative is building a national provider network with agents on Claude

Curative’s deal-making agent negotiates 2,000+ provider contracts a week.

Claude Platform 1 more: Claude Code
Article
May 27, 2026

How CodeRabbit used Claude to build an agent orchestration system

CodeRabbit built a layer on Claude that sits between a coding request and a coding agent, producing a structured coding plan the team can review before any code gets generated.

Claude Code

Video
1 min watch

The Claude founders playbook

Before you build your startup, ask Claude to argue against it. Our founder's playbook splits building a startup into four stages: idea, MVP, launch, and scale. Each one has something to prove before you move on, and this video covers what to ask Claude at each.
